# Glean Client REST API — Endpoint Reference

All requests are `POST` with a JSON body to `${GLEAN_BASE_URL}/rest/api/v1/...` with these
headers:

```
Authorization: Bearer ${GLEAN_API_TOKEN}
Content-Type: application/json
```
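
Because every call shares the same method, path prefix, and headers, it can help to wrap them once. A minimal sketch, where `glean_post` is a hypothetical helper name (not part of Glean's API or tooling) and stripping a trailing slash from the base URL is an added convenience:

```bash
# Hypothetical helper: POST a JSON body to a Client API endpoint.
# Usage: glean_post <endpoint> <json-body>
glean_post() {
  # Fail early with a clear message if either variable is unset or empty.
  : "${GLEAN_BASE_URL:?not set}" "${GLEAN_API_TOKEN:?not set}"

  # ${VAR%/} drops one trailing slash; -d makes curl send a POST.
  curl -sS "${GLEAN_BASE_URL%/}/rest/api/v1/$1" \
    -H "Authorization: Bearer ${GLEAN_API_TOKEN}" \
    -H "Content-Type: application/json" \
    -d "$2"
}
```

Usage: `glean_post search '{"query": "vacation policy", "requestOptions": {"facetBucketSize": 10}}'`.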

Official docs: `https://developers.glean.com/api/client-api/search/overview`. This reference
covers the three endpoints the skill uses; Glean's full Client API has many more (chat,
collections, people, autocomplete) that Glean-compatible backends may not implement.

## Table of contents

- [POST /rest/api/v1/search](#post-restapiv1search)
- [POST /rest/api/v1/getdocuments](#post-restapiv1getdocuments)
- [POST /rest/api/v1/feedback](#post-restapiv1feedback)
- [Datasource names](#datasource-names)
- [Error shapes](#error-shapes)

## POST /rest/api/v1/search

Retrieve ranked results from the index for a query and optional filters.

### Request

| Field | Type | Notes |
|---|---|---|
| `query` | string | The search terms. Required for meaningful results. |
| `pageSize` | integer | How many results to return. Servers may return fewer. |
| `cursor` | string | Opaque pagination token from a previous response. Omit for page 1. |
| `requestOptions` | object | Filters and hints — see below. |
| `timeoutMillis` | integer | Server-side timeout in milliseconds; the server returns `408` if it is exceeded. |
| `maxSnippetSize` | integer | Hint for snippet length in characters. |
| `disableSpellcheck` | boolean | Don't auto-correct the query. |

`requestOptions`:

| Field | Type | Notes |
|---|---|---|
| `datasourceFilter` | string | Restrict to one source app (e.g. `"slack"`). |
| `datasourcesFilter` | array of string | Restrict to several source apps. |
| `facetFilters` | array of FacetFilter | Structured filters — entries are AND'd. |
| `facetBucketSize` | integer | Required by real Glean (max facet buckets to return). Always include it; harmless on backends that ignore facets. |

`FacetFilter`:

| Field | Type | Notes |
|---|---|---|
| `fieldName` | string | Facet to filter on. `datasource` is universally supported; real Glean also supports `type`, `tag`, `author`, `last_updated_at`, and datasource-specific facets. |
| `values` | array | `{"value": "...", "relationType": "EQUALS"}`. Values within one filter are OR'd. `relationType` is one of `EQUALS`, `ID_EQUALS`, `LT`, `GT`, `NOT_EQUALS`. |
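
The two combination rules (AND across filters, OR within a filter's `values`) are easiest to see in a request body. A minimal sketch for real Glean, which supports the `type` facet; `build_filtered_query` is a hypothetical helper and `DOC_TYPE` is a placeholder, since valid types depend on the datasource:

```bash
# Hypothetical helper: print a /search body meaning
#   (datasource = confluence OR gdrive) AND (type = <doc-type>)
# Usage: build_filtered_query <query> <doc-type>
build_filtered_query() {
  jq -nc --arg q "$1" --arg doctype "$2" '
    def equals: {value: ., relationType: "EQUALS"};
    {
      query: $q,
      requestOptions: {
        facetBucketSize: 10,
        facetFilters: [
          # Two values in one filter: either may match (OR).
          {fieldName: "datasource", values: (["confluence", "gdrive"] | map(equals))},
          # A second filter entry: must also match (AND).
          {fieldName: "type", values: [$doctype | equals]}
        ]
      }
    }'
}

# Replace DOC_TYPE with a type value that your datasource uses.
build_filtered_query "vacation policy" "DOC_TYPE"
```

Building the body with `jq --arg` rather than string interpolation keeps quotes in the query from producing malformed JSON.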

### Response

| Field | Type | Notes |
|---|---|---|
| `results` | array of SearchResult | Ranked best-first. |
| `trackingToken` | string | Search-level token. |
| `requestID` | string | For correlating server logs. |
| `cursor` | string | Pass back verbatim for the next page. Absent on the last page. |
| `hasMoreResults` | boolean | Whether another page exists. |
| `backendTimeMillis` | integer | Server processing time in milliseconds. |
| `facetResults` | array | Facet bucket counts (real Glean; optional elsewhere). |
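
`cursor` and `hasMoreResults` together drive pagination. One way to loop over pages is sketched here; `search_all` is a hypothetical helper, and the page size of 10 and default cap of 3 pages are arbitrary choices:

```bash
# Hypothetical helper: print one compact SearchResult per line across pages.
# Usage: search_all <query> [max-pages]
search_all() {
  local query="$1" max_pages="${2:-3}" cursor="" page=0 body resp
  while [ "$page" -lt "$max_pages" ]; do
    # Omit "cursor" on page 1; pass it back verbatim afterwards.
    body=$(jq -nc --arg q "$query" --arg c "$cursor" \
      '{query: $q, pageSize: 10, requestOptions: {facetBucketSize: 10}}
       + (if $c == "" then {} else {cursor: $c} end)')

    # -f makes curl exit non-zero on HTTP errors instead of printing the body.
    resp=$(curl -fsS "${GLEAN_BASE_URL}/rest/api/v1/search" \
      -H "Authorization: Bearer ${GLEAN_API_TOKEN}" \
      -H "Content-Type: application/json" \
      -d "$body") || return 1

    printf '%s' "$resp" | jq -c '.results[]?'

    # Stop when the server reports no more pages or sends no cursor.
    cursor=$(printf '%s' "$resp" \
      | jq -r 'if .hasMoreResults == false then "" else (.cursor // "") end')
    [ -n "$cursor" ] || break
    page=$((page + 1))
  done
}
```

A short page is not a stop signal on its own, since servers may return fewer than `pageSize` results.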

`SearchResult`:

| Field | Type | Notes |
|---|---|---|
| `trackingToken` | string | Per-result token — keep it for feedback. |
| `title` | string | Document title. |
| `url` | string | Permalink to the document in its source system. |
| `snippets` | array | `{"text": "...", "snippet": "..."}` — match-centered preview. Prefer `text`; `snippet` is **deprecated** and may contain highlight markers. |
| `document` | Document | See below. |
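
A small sketch of reading these fields so that `text` wins over the deprecated `snippet` and the per-result token is kept for feedback. `summarize_results` is a hypothetical helper, and the sample payload is made up for illustration:

```bash
# Hypothetical helper: read a /search response on stdin and print
# "<trackingToken> TAB <title> TAB <preview>" for each result.
summarize_results() {
  jq -r '.results[]?
    | [ .trackingToken,
        .title,
        # First snippet only: prefer text, fall back to snippet, then to "".
        ((.snippets // [])[0] | .text // .snippet // "") ]
    | @tsv'
}

# Placeholder payload, not a real Glean response.
printf '%s' '{"results": [{"trackingToken": "t1", "title": "Doc A",
  "snippets": [{"text": "clean preview", "snippet": "legacy preview"}]}]}' \
  | summarize_results
```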

`Document`:

| Field | Type | Notes |
|---|---|---|
| `id` | string | Index-wide document ID — what `/getdocuments` takes. |
| `datasource` | string | Source app name (see [Datasource names](#datasource-names)). |
| `docType` | string | Datasource-specific type. |
| `title` | string | Document title. |
| `url` | string | Document URL. |
| `metadata` | object | `datasource`, `documentId`, `createTime`, `updateTime`, `author`, ... |

### Example

```bash
curl -sS "${GLEAN_BASE_URL}/rest/api/v1/search" \
  -H "Authorization: Bearer ${GLEAN_API_TOKEN}" \
  -H "Content-Type: application/json" \
  -d '{
    "query": "vacation policy",
    "pageSize": 5,
    "requestOptions": {
      "facetBucketSize": 10,
      "datasourcesFilter": ["confluence", "gdrive"]
    }
  }' | jq '{
    hits: [.results[] | {title, url, datasource: .document.datasource, id: .document.id}],
    cursor, hasMoreResults
  }'
```

## POST /rest/api/v1/getdocuments

Fetch full document details (including text content) by document ID.

### Request

| Field | Type | Notes |
|---|---|---|
| `documentSpecs` | array | Required. Each entry is `{"id": "..."}` (preferred) or `{"url": "..."}` (real Glean only). |
| `includeFields` | array of string | `["DOCUMENT_CONTENT"]` asks for full text. Real Glean omits content unless requested; compatible backends may always include it. |
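
The IDs for `documentSpecs` usually come from `document.id` in a search response. A minimal sketch of that hand-off, where `specs_from_search` is a hypothetical helper and the default of 3 documents is an arbitrary choice:

```bash
# Hypothetical helper: read a /search response on stdin and print a
# /getdocuments request body for the top N hits.
# Usage: specs_from_search [n]
specs_from_search() {
  jq -c --argjson n "${1:-3}" '{
    # Skip results without an ID, keep rank order, take the first n.
    documentSpecs: ([.results[]? | .document.id | select(. != null)] | .[:$n] | map({id: .})),
    # Request content explicitly so real Glean includes it.
    includeFields: ["DOCUMENT_CONTENT"]
  }'
}
```

The output can be piped into the `/getdocuments` call by passing `-d @-` to `curl`, which reads the body from stdin.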

### Response

`documents` is an object keyed by the requested ID or URL. Each value is either the `Document` object **directly** (no wrapper):

```json
{"id": "...", "title": "...", "url": "...", "datasource": "...", "docType": "...",
 "content": {"fullTextList": ["...", "..."]}, "metadata": {...}}
```

or, when the document is missing or not visible to the caller, an error entry whose `error` is a plain string:

```json
{"error": "Document not found"}
```

`content.fullTextList` is the document's plain text in reading order, split into segments
(sections or chunks; boundaries are backend-specific). Concatenate the segments for the full text.
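
When several documents are requested, one response can mix both value shapes, so each entry needs its own check. A sketch, assuming newline is an acceptable segment separator; `flatten_documents` and its output fields (`key`, `text`) are hypothetical:

```bash
# Hypothetical helper: read a /getdocuments response on stdin and print one
# compact JSON object per requested ID or URL.
flatten_documents() {
  jq -c '(.documents // {}) | to_entries[]
    | if .value.error then
        {key, error: .value.error}
      else
        # Real Glean omits content unless DOCUMENT_CONTENT was requested; use "" then.
        {key, title: .value.title,
         text: ((.value.content.fullTextList // []) | join("\n"))}
      end'
}
```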

### Example

```bash
curl -sS "${GLEAN_BASE_URL}/rest/api/v1/getdocuments" \
  -H "Authorization: Bearer ${GLEAN_API_TOKEN}" \
  -H "Content-Type: application/json" \
  -d '{"documentSpecs": [{"id": "12345"}], "includeFields": ["DOCUMENT_CONTENT"]}' \
  | jq -r '.documents["12345"] |
      if .error then "ERROR: \(.error)"
      else .content.fullTextList | join("\n")
      end'
```

## POST /rest/api/v1/feedback

Report user or agent actions on search results so the ranker can learn from them.

### Request

| Field | Type | Notes |
|---|---|---|
| `event` | string | Required. `UPVOTE`, `DOWNVOTE`, `CLICK`, `VIEW`, `DISMISS`, `SEEN`, ... |
| `trackingTokens` | array of string | Required. Per-result tokens from search results. |

Events the skill uses:

| Event | Meaning |
|---|---|
| `UPVOTE` / `CLICK` / `VIEW` | The result was useful — you read it and relied on it. |
| `DOWNVOTE` / `DISMISS` | The result was not useful — you opened or considered it and rejected it. |
| `SEEN` | Impression only. Usually unnecessary — backends record impressions at search time. |

### Response

`200` with an empty body (real Glean) or `{"status": "ok", "recorded": N}` (compatible
backends). Either way, any `2xx` status means the feedback was recorded.

### Example

```bash
curl -sS "${GLEAN_BASE_URL}/rest/api/v1/feedback" \
  -H "Authorization: Bearer ${GLEAN_API_TOKEN}" \
  -H "Content-Type: application/json" \
  -d '{"event": "UPVOTE", "trackingTokens": ["token-from-search-result"]}' \
  -w '%{http_code}\n' -o /dev/null
```
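
Each request carries a single `event`, so useful and rejected results go out as separate calls, each with its own batch of tokens. A minimal sketch that judges success by status code alone; `send_feedback` is a hypothetical helper:

```bash
# Hypothetical helper: report one event for one or more per-result tokens.
# Usage: send_feedback <event> <token>...
send_feedback() {
  local event="$1" body code
  shift
  [ "$#" -gt 0 ] || return 0   # nothing to report

  # -R -n with "inputs" turns each input line into a JSON string.
  body=$(printf '%s\n' "$@" \
    | jq -Rnc --arg event "$event" '{event: $event, trackingTokens: [inputs]}')

  # Discard the body (it differs between backends) and keep the status code.
  code=$(curl -sS "${GLEAN_BASE_URL}/rest/api/v1/feedback" \
    -H "Authorization: Bearer ${GLEAN_API_TOKEN}" \
    -H "Content-Type: application/json" \
    -o /dev/null -w '%{http_code}' \
    -d "$body") || return 1

  case "$code" in
    2??) return 0 ;;
    *) echo "feedback failed: HTTP $code" >&2; return 1 ;;
  esac
}
```

Usage, with placeholder tokens: `send_feedback UPVOTE token-a token-b`, then `send_feedback DOWNVOTE token-c`.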

## Datasource names

Datasource values are lowercase app names. Common ones:

| Datasource | Source |
|---|---|
| `gdrive` | Google Drive |
| `slack` | Slack |
| `confluence` | Atlassian Confluence |
| `jira` | Atlassian Jira |
| `github` | GitHub |
| `gmail` | Gmail |
| `salesforce` | Salesforce |
| `notion` | Notion |
| `linear` | Linear |
| `asana` | Asana |

Backends may expose additional internal datasource names (wikis, ticketing, people
directories). When a datasource filter returns nothing, retry without the filter — the
backend may use a different name for that source than real Glean does.
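
That fallback can be sketched as follows; `run_search` and `search_with_fallback` are hypothetical helpers, and an empty or missing `results` array is taken to mean "nothing":

```bash
# Hypothetical helper: POST a body to /search; non-zero exit on HTTP errors.
run_search() {
  curl -fsS "${GLEAN_BASE_URL}/rest/api/v1/search" \
    -H "Authorization: Bearer ${GLEAN_API_TOKEN}" \
    -H "Content-Type: application/json" \
    -d "$1"
}

# Hypothetical helper: try a filtered search, then retry unfiltered if empty.
# Usage: search_with_fallback <query> <datasource>
search_with_fallback() {
  local base filtered resp
  base=$(jq -nc --arg q "$1" '{query: $q, requestOptions: {facetBucketSize: 10}}')
  filtered=$(printf '%s' "$base" \
    | jq -c --arg s "$2" '.requestOptions.datasourceFilter = $s')

  resp=$(run_search "$filtered") || return 1
  # In jq, both [] and null have length 0.
  if [ "$(printf '%s' "$resp" | jq '.results | length')" -eq 0 ]; then
    echo "no results for datasource $2; retrying without the filter" >&2
    resp=$(run_search "$base") || return 1
  fi
  printf '%s\n' "$resp"
}
```

Piping the unfiltered response through `jq -r '[.results[]? | .document.datasource] | unique[]'` lists the datasource names that appear in those results, which can reveal what this backend calls the source.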

## Error shapes

| Status | Meaning | Body / handling |
|---|---|---|
| `400` | Malformed request (bad cursor, missing required field) | usually empty or unstructured on real Glean; compatible backends may return `{"detail": "..."}` |
| `401` / `403` | Credential not configured or lacks access | `403` on `/search` returns an `ErrorInfo` object — see below |
| `408` | Search timed out | retry with a narrower query or a datasource filter |
| `422` | Query invalid (unparseable operators, unknown enum value) | `ErrorInfo` object — see below |
| `429` | Rate limited | back off and retry once |
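
The `408` and `429` rows describe handling that can be scripted. A minimal sketch, where `search_with_retry` and `BACKOFF_SECONDS` are hypothetical names and the 2-second default delay is an assumption:

```bash
# Hypothetical helper: POST to /search, retrying once on 429.
# Prints the final body; returns 0 on 2xx and 1 otherwise.
# Usage: search_with_retry <json-body>
search_with_retry() {
  local out code attempt
  out=$(mktemp)
  for attempt in 1 2; do
    # Body goes to the temp file; "000" stands for a transport-level failure.
    code=$(curl -sS "${GLEAN_BASE_URL}/rest/api/v1/search" \
      -H "Authorization: Bearer ${GLEAN_API_TOKEN}" \
      -H "Content-Type: application/json" \
      -o "$out" -w '%{http_code}' \
      -d "$1") || code=000
    if [ "$code" = 429 ] && [ "$attempt" = 1 ]; then
      sleep "${BACKOFF_SECONDS:-2}"   # assumed delay
    else
      break
    fi
  done
  cat "$out"
  rm -f "$out"

  case "$code" in
    2??) return 0 ;;
    408) echo "timed out: narrow the query or add a datasource filter" >&2 ;;
    *) echo "search failed: HTTP $code" >&2 ;;
  esac
  return 1
}
```

`408` is reported rather than retried because the caller has to change the request first.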

Real Glean's structured error body (`/search` `403` and `422`) is an `ErrorInfo` object:

```json
{"errorMessages": [{"source": "...", "errorMessage": "..."}]}
```

Other 4xx responses (and all `/getdocuments` errors) have no published body schema and may be empty or plain text. Compatible backends sometimes return `{"detail": "..."}` instead — treat that as a backend convention, not part of Glean's spec.

An HTML body (rather than JSON) on any status almost always means `GLEAN_BASE_URL` points at the web UI host instead of the API/backend host.
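
Since an error body may be `ErrorInfo`, `{"detail": "..."}`, HTML, plain text, or empty, a parser should tolerate all five. A sketch, where `describe_error` is a hypothetical helper and matching on `<html` is an assumed heuristic for spotting a web page:

```bash
# Hypothetical helper: read an error body on stdin and print a readable message.
describe_error() {
  local body msg
  body=$(cat)
  if [ -z "$body" ]; then
    echo "(empty error body)"
  # jq -e exits non-zero on invalid JSON or a null result, so we fall through.
  elif msg=$(printf '%s' "$body" | jq -er '
      if .errorMessages
      then .errorMessages | map("\(.source): \(.errorMessage)") | join("; ")
      else .detail
      end' 2>/dev/null); then
    printf '%s\n' "$msg"
  elif printf '%s' "$body" | grep -qi '<html'; then   # assumed heuristic
    echo "HTML response: check that GLEAN_BASE_URL points at the API host"
  else
    printf '%s\n' "$body"   # plain text or unrecognized JSON, shown as-is
  fi
}
```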
